2026 Agentic Coding Trends Report

In 2025, coding agents moved from experimental tools to production systems that ship real features to real customers. Engineering teams discovered that AI can now handle entire implementation workflows: writing tests, debugging failures, generating documentation, and navigating increasingly complex codebases.

Drawing on our own experience working with customers, this report identifies eight trends we predict will define agentic coding in 2026. These predictions fall into three categories: foundation trends that we believe will reshape how development work happens, capability trends that we expect will expand what agents can accomplish, and impact trends that we anticipate will affect business outcomes and organizational structures.
