Building Effective AI Agents: Architecture Patterns and Implementation Frameworks

Accelerate your enterprise AI transformation with proven strategies from Anthropic's customers and internal teams.

For companies across industries, agents offer the potential to scale operations in ways current automation cannot: they can take on open-ended problem-solving, dynamic decision-making, and complex multistep processes where the path forward isn't predetermined. This guide covers real-world use cases, architecture patterns ranging from single agents to multi-agent orchestration, and a decision framework for matching the right pattern to your use case.

Building effective AI agents: Architecture patterns | Claude by Anthropic