Claude Cowork product guide

Most AI tools are conversational. You ask a question in a chat window and get an answer back, but the work of turning that answer into a finished deliverable (a deck, a doc, a spreadsheet, a sent email) is still yours.

Claude Cowork is built for the work, not just the answer. It's a version of Claude that reads and writes files on your computer, uses your connected work apps, and runs multi-step tasks on your behalf. This guide is for analysts, PMs, operators, researchers, marketers, recruiters, and anyone else whose day is spent moving information between systems.
