Claude for the financial industry

AI is rapidly transforming financial services. As executives face margin, talent, and regulatory pressures, they are embracing AI for faster, better answers.

This guide walks through each product, offers customer examples from across the industry, and shares tips on how to roll out Claude inside your firm.
