Claude for the legal industry

The legal profession is at an inflection point. The work is getting more demanding: matters are more complex, clients expect faster turnaround, and hiring is harder than it used to be. At the same time, AI has matured from a curiosity into a practical tool that can ease all three pressures. Firms and legal departments that adopt it thoughtfully now will be better positioned for what comes next.

This guide walks through each Claude product, presents customer examples from across the legal industry, and shares tips for rolling out Claude inside your organization.
