Claude Science product guide

Claude Science (in beta) is Anthropic's answer to the toil that taxes every experiment: an application for every digital step of life science research, built to run next to the scientist's data and produce results that can be traced, reproduced, and defended.

This guide first covers which Claude surface to reach for and when, then goes deep on deploying Claude Science inside a research organization, with customer examples, a rollout roadmap, and answers to the questions CIOs and IT leaders ask.
