Deploying Claude across your organization: How Anthropic uses Cowork

A practical guide for deploying Claude Cowork across your business, with use cases, timelines, and lessons from Anthropic and other organizations.

This guide walks through deploying Claude Cowork across a business function: where to start, how to structure a pilot, and how to scale what works. The examples come from Anthropic's own finance, legal, sales, and product teams, and from customers running Claude Cowork in production, including Thomson Reuters, Zapier, and Jamf.
