The Financial Services Guide to Building Autonomous AI Agents

In this guide, we'll demonstrate how to build secure, scalable AI agents with Claude, Anthropic's family of state-of-the-art foundation models designed for safety and reliability, and how to deploy them through Amazon Bedrock's fully managed generative AI infrastructure.

Ready to move beyond AI experiments to production-scale deployments that meet the compliance, security, and performance standards your financial institution requires?
