Scaling Agentic Coding Across Your Organization

Over the last year, agentic coding tools like Claude Code have become table stakes for engineers and a force multiplier for organizations of all sizes. Technical leaders now face a critical question: How do you scale these tools from a handful of early adopters to an entire engineering organization?

Drawing on insights from Anthropic's Applied AI team and lessons learned from our customers, this guide shares best practices for rolling out agentic coding tools across your organization.
