The 2026 State of AI Agents Report

Over the past several months, AI agents have moved from experimental technology to infrastructure that enterprises run in production. Unlike traditional software, which waits for human input, agents reason through problems, make decisions, and act autonomously, handling everything from multi-step coding workflows to cross-functional business processes.

In partnership with the research firm Material, we surveyed over 500 technical leaders in the United States, across company sizes and industries, to understand how organizations use agents today and where they see opportunity in 2026. What emerged is a clear picture of a technology in transition: from task automation to strategic impact, from single-function pilots to cross-functional deployment, and from incremental efficiency gains to fundamental shifts in how work gets done.
