The AI investment firm

This guide is for investment and trading firms: hedge funds, systematic managers, market makers, digital-asset firms, private equity and private credit firms, venture capital firms, wealth managers, and financial advisors. The firms furthest along the AI adoption curve have moved from piloting AI at the edges of their processes to rebuilding their operating models: how the work is divided, who does it, and how it is controlled.

When Claude takes the first pass at routine, time-consuming work like updating models after earnings or reconciling positions and cash, people can spend more of their time making the decisions that determine returns and carrying them out. Getting there is as much a people and process change as a technology change. Employees can take on work they used to delegate or never had time for. Firms add roles they didn't need before, such as embedded AI engineers, who sit with the investment teams and build agents for the work analysts want to hand off, and owners for both the skills Claude follows and the evals that test its work.

In this guide, we draw on our work with buy-side firms to outline best practices for AI adoption and the work Claude takes on for each team.
