The Code Modernization Playbook

IT and engineering organizations are at a crossroads. Do you maintain legacy systems or upgrade them? Keep the lights on, or allocate precious engineering resources to migrating your codebase to Python or Java? Stick with your battle-tested monolith, or embark on the complex journey of decomposing it into microservices?

The good news? You don't have to choose between modernizing your code and shipping your next great feature. This playbook delivers actionable strategies for identifying the modernization opportunities that offer a high return on investment (ROI) and align with your business objectives.
