The Complete Guide to Building Skills for Claude

A skill is a set of instructions, packaged as a simple folder, that teaches Claude how to handle specific tasks or workflows. Instead of re-explaining your preferences, processes, and domain expertise in every conversation, you can use a skill to teach Claude once and benefit every time.
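
To make the "instructions in a folder" idea concrete, here is a minimal sketch that writes one to disk. It assumes the folder holds a `SKILL.md` file with a short YAML header (`name` and `description`) followed by the instructions. The `create_skill` helper, the `weekly-report` name, and the sample text are hypothetical, so treat this as an illustration rather than a complete specification.

```python
import json
import tempfile
from pathlib import Path


def create_skill(parent: Path, name: str, description: str, instructions: str) -> Path:
    """Hypothetical helper: create a skill folder containing a single SKILL.md."""
    skill_dir = parent / name
    skill_dir.mkdir(parents=True, exist_ok=True)

    # Assumed layout: a YAML header between "---" lines, then the instructions.
    # json.dumps wraps the description in double quotes, so a colon inside it
    # does not break the YAML.
    content = (
        "---\n"
        f"name: {name}\n"
        f"description: {json.dumps(description)}\n"
        "---\n\n"
        f"{instructions}\n"
    )
    (skill_dir / "SKILL.md").write_text(content, encoding="utf-8")
    return skill_dir


# Hypothetical example: preferences you would otherwise repeat in every chat.
skill_dir = create_skill(
    Path(tempfile.mkdtemp()),
    name="weekly-report",
    description="Drafts weekly status reports. Use when asked for a weekly update.",
    instructions=(
        "1. Open with a two-sentence summary.\n"
        "2. List completed work, then blockers.\n"
        "3. Keep the report under 300 words."
    ),
)
print((skill_dir / "SKILL.md").read_text(encoding="utf-8"))
```

Because the instructions live in an ordinary text file, you can edit, version, and share them like any other document.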

This guide covers everything you need to know to build effective skills, from planning and structure to testing and distribution. Whether you're building a skill for yourself, your team, or the community, you'll find practical patterns and real-world examples throughout.
