The Enterprise AI Transformation Guide

92% of companies plan to invest in generative AI (GenAI) over the next three years, yet only 1% believe their investments have reached full maturity. Investment alone won't close that gap.

Working alongside industry leaders like Cox Automotive, Thomson Reuters, and NBIM, Anthropic has developed a proven three-step approach to driving enterprise AI transformation at scale.
