The Enterprise AI Transformation Guide for Life Sciences

Life sciences organizations are putting frontier AI into the hands of their scientists and regulatory teams, and the early movers are seeing real gains in how quickly they can work.

Working alongside our customers, Anthropic has developed a proven approach to bringing AI to life sciences organizations, one built for the realities of regulated science.
