The Enterprise AI Transformation Guide for Retail

Retail leaders face intense pressure: margins are razor-thin, Amazon and digital-native brands are raising expectations for customer experience, and customers demand both instant gratification and personalized service.

Working alongside retail leaders such as Shopify, L'Oréal, and Lotte Homeshopping, Anthropic has developed a structured, three-step approach to enterprise AI transformation: lay your foundation with stakeholder alignment and governance, launch strategic pilots designed for quick, high-impact wins, and scale what works while building organizational capability.
