The Founder's Playbook: Building an AI-Native Startup

AI is reshaping how startups are built. Founders who've never written a line of code are shipping production applications today, and the lean 10-person unicorn has gone from scrappy underdog story to deliberate plan of action.

This playbook remaps the four core stages of the startup journey (Idea, MVP, Launch, and Scale) to reflect that shift. We examine what each stage looks like when AI is central to your technical and organizational development, which tools fit each stage, and how founders using those tools are compressing their timelines.
