Zero Trust for AI Agents

A security framework for deploying autonomous AI agents in the enterprise.

In this guide, we'll show how to apply Zero Trust to agentic deployments while addressing current threat vectors. We start by establishing secure foundational capabilities through a tiered framework, then move on to running defensive operations at the speed autonomous threats demand.
